<!-- Copyright 2026 Anthropic PBC -->
<!-- SPDX-License-Identifier: Apache-2.0 -->

---
name: eval-audit-and-sweep
description: This skill should be used when a user wants to (a) audit the quality and reliability of an existing LLM evaluation suite, or (b) run a parameter sweep over that eval to determine which Claude model and inference parameters give the best quality-per-dollar and quality-per-second for their specific task. The guidance is framework-agnostic and applies to any eval framework (custom harnesses, tau-bench, inspect-ai, pytest-based, etc.).
---

# Eval Audit and Sweep

This skill is an example exercise for the "Picking the Right Model" workshop at Code with Claude. It is a two-phase playbook for getting trustworthy cost-quality numbers out of an existing LLM eval. Phase 1 audits the eval for common reliability issues. Phase 2 wraps the eval in a model/parameter sweep and produces a recommendation. The phases are independent: a user may ask for only the audit, only the sweep, or both.
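
To make "cost-quality numbers" concrete, here is a minimal sketch of how the trials for one model/parameter configuration might be reduced to quality-per-dollar and quality-per-second. The `Trial` record, its field names, `summarize_cell`, and the ratio-of-means definitions are assumptions for illustration; the sample values are placeholders, not measurements.

```python
from dataclasses import dataclass
from statistics import mean


@dataclass(frozen=True)
class Trial:
    """Hypothetical record of one full eval pass for one configuration."""
    score: float      # assumed: grader output, higher is better
    cost_usd: float   # assumed: mean dollar cost per example
    latency_s: float  # assumed: mean wall-clock seconds per example


def summarize_cell(trials: list[Trial]) -> dict[str, float]:
    """Average the trials, then divide quality by cost and by latency."""
    if not trials:
        raise ValueError("need at least one trial")
    quality = mean(t.score for t in trials)
    cost = mean(t.cost_usd for t in trials)
    latency = mean(t.latency_s for t in trials)
    if cost <= 0 or latency <= 0:
        raise ValueError("cost and latency must be positive")
    return {
        "quality": quality,
        # Assumed definition: ratio of means, not mean of per-trial ratios.
        "quality_per_dollar": quality / cost,
        "quality_per_second": quality / latency,
    }


# Placeholder values for illustration only.
summary = summarize_cell([Trial(0.5, 0.25, 2.0), Trial(1.0, 0.25, 4.0)])
print(summary)
```

The sketch reports raw `quality` next to the ratios because a very cheap configuration can score well per dollar while still failing the task.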

The skill contains guidance and example snippets only; it ships no runnable scripts, because every eval framework is structured differently. Claude is expected to read the user's eval code, apply the principles in the reference files, and write whatever glue code that specific codebase needs.

## How to use this skill

1. **Locate the eval.** Find the golden set, the judge/scoring function, and the entrypoint that runs one full pass. If the user has not pointed at a specific directory, ask.

2. **Decide which phase(s) apply.** If the user says "is my eval any good" or "review my eval," run Phase 1. If they say "which model should I use" or "what's the cheapest config that still passes," run Phase 2. If they ask for both, or the request is ambiguous, run Phase 1 first, because a sweep over a broken eval produces misleading numbers.

3. **Read the relevant reference file before acting:**
   - `references/audit.md` for Phase 1: the health-check checklist (task design, harness design, metrics hygiene, and grader design including LLM-judge biases) and how to report findings in measured, non-dogmatic language.
   - `references/sweep.md` for Phase 2: choosing the grid, instrumenting per-cell metrics, plotting, and stating a one-sentence recommendation. That file links out to harness-specific companions where they exist.

4. **Check in before launching.** Use `AskUserQuestion` to confirm the following in one pass:
   - Model access. Default to all three families pre-selected, and phrase the question as "deselect any model you don't have API access to" rather than "which do you want."
   - How many examples to run per cell.
   - How many trials to average over.
   - A concurrency cap, if the user is worried about rate limits.

   The grid is the full cross-product of every model the user can call and all applicable parameter dimensions; do not invite the user to trim it. If fewer than two models survive the access check, say so before launching: the result will only rank parameter settings within one model, not answer "which model."

5. **Adapt, do not transplant.** The reference files contain example code fragments. They are illustrations of the pattern, not drop-in scripts; reshape them to fit the user's framework.
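
The grid rule and access check in step 4 can be sketched as follows, assuming "applicable parameter dimensions" means that each model may expose a different set of parameters. The function `plan_sweep`, the model names, the parameter names, and the counts are all hypothetical placeholders to be reshaped for the user's framework.

```python
from itertools import product


def plan_sweep(accessible_models, dims_by_model, examples_per_cell, trials):
    """Hypothetical helper: expand the full grid and flag a single-model sweep."""
    if not accessible_models:
        raise ValueError("no models survived the access check")

    cells = []
    for model in accessible_models:
        # Assumed: each model lists only the dimensions that apply to it.
        dims = dims_by_model.get(model, {})
        names = sorted(dims)
        # Full cross-product; a model with no dimensions still yields one cell.
        for values in product(*(dims[name] for name in names)):
            cells.append({"model": model, **dict(zip(names, values))})

    warnings = []
    if len(accessible_models) < 2:
        warnings.append(
            "Only one model is available: the sweep will rank parameter "
            "settings within that model, not answer 'which model'."
        )

    return {
        "cells": cells,
        # One run per example, per trial, per cell.
        "total_runs": len(cells) * examples_per_cell * trials,
        "warnings": warnings,
    }


# Placeholder model and parameter names, not real identifiers.
dims_by_model = {
    "model-a": {"param_x": [1, 2], "param_y": ["low", "high"]},
    "model-b": {"param_x": [1, 2]},
}
plan = plan_sweep(["model-a", "model-b"], dims_by_model, examples_per_cell=20, trials=3)
print(len(plan["cells"]), plan["total_runs"])  # 6 360
```

Because the grid itself is not trimmed, the examples-per-cell and trial counts are the settings that control `total_runs`.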
