<!-- Copyright 2026 Anthropic PBC -->
<!-- SPDX-License-Identifier: Apache-2.0 -->

# Phase 2: Parameter sweep and analysis

> **Harness-specific companions.** This file is framework-agnostic. If the eval under test has a companion file in this directory, read it after this one for the concrete patch locations, CLI flags, and result-file fields:
> - `tau2-bench.md` for Sierra's tau2-bench (including the workshop's pre-selected 20-task airline subset).

The goal of the sweep is to answer one question for the user: **for this task, which (model, parameters) cell gives the best quality per dollar and per second?** The answer is almost never "the biggest model with everything turned on," and the only way to know is to measure.

## 1. Choosing the grid

Use the latest release in each model family and cross the two reasoning knobs fully. They are independent: `output_config.effort` is a behavioural signal (how proactively the model explores, gathers context, and invests in thoroughness) that applies whether or not `thinking` is on, while `thinking: {"type": "adaptive"}` toggles the extended-thinking block. As of early 2026:

| Dimension | Values | Notes |
|---|---|---|
| `model` | `claude-haiku-4-5`, `claude-sonnet-4-6`, `claude-opus-4-7` | Latest per family. |
| `thinking` | off, adaptive | Sent as `thinking: {"type": "adaptive"}`. Haiku does not accept adaptive, so its "on" cell uses `{"type": "enabled", "budget_tokens": 4096}`, the one place `budget_tokens` is still required. |
| `effort` | `low`, `medium`, `high` | Sent as top-level `output_config: {"effort": ...}`. Sonnet and Opus only; Haiku has no effort parameter. `max` exists but is model-specific (currently Opus 4.6 only), so leave it out unless the user asks. |
| trials | 3 | Independent repeats of the same task set, averaged. |

That gives 2 Haiku cells + 6 Sonnet cells + 6 Opus cells = 14 cells per trial. Send the native Anthropic parameters; avoid LiteLLM's generic `reasoning_effort` kwarg, which maps to the legacy `thinking.type.enabled` form that Opus 4.7 rejects and that mislabels cells on older models. This API surface has moved between releases, so it is usually worth re-checking the extended-thinking and effort docs (https://platform.claude.com/docs/en/build-with-claude/extended-thinking) before patching a harness.
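
A minimal sketch of the grid and the per-cell request fields from the table above. `build_grid` and `request_params` are hypothetical helper names, and expressing "off" by omitting the `thinking` field is an assumption to check against the current docs.

```python
from itertools import product

EFFORTS = ("low", "medium", "high")
# Haiku has no effort parameter, so it gets a single None slot.
MODELS = {
    "claude-haiku-4-5": (None,),
    "claude-sonnet-4-6": EFFORTS,
    "claude-opus-4-7": EFFORTS,
}

def build_grid():
    """Hypothetical helper: every (model, thinking, effort) cell for one trial."""
    return [
        (model, thinking, effort)
        for model, efforts in MODELS.items()
        for thinking, effort in product(("off", "on"), efforts)
    ]

def request_params(model, thinking, effort):
    """Hypothetical helper: the request-body fields that differ between cells."""
    params = {"model": model}
    if thinking == "on":
        if "haiku" in model:
            # Haiku does not accept adaptive thinking.
            params["thinking"] = {"type": "enabled", "budget_tokens": 4096}
        else:
            params["thinking"] = {"type": "adaptive"}
    # Assumption: "off" is expressed by leaving the thinking field out.
    if effort is not None:
        params["output_config"] = {"effort": effort}
    return params

print(len(build_grid()))  # 14
```

Keeping the model-specific branch in one function means the cell label and the payload actually sent cannot drift apart.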

Confirm model access with the user (all three families pre-selected by default; only drop one if they lack API access to it) and how many trials to average. Do not ask them to prune the grid. If only one model is left after the access check, flag before launching that the sweep will rank parameter settings within that model but will not produce a cross-model comparison.

### Holding everything else constant

A sweep is only meaningful if every cell sees the same tasks under the same conditions. In practice that usually means pinning a seed or an explicit task-ID list so each cell runs identical examples, and, for evals with a simulated user or judge model, fixing that model across all cells. Before varying the seed to add trials, read the harness source to confirm the seed only perturbs sampling randomness and not which tasks are selected; if task selection is seed-dependent, hold the seed fixed and rely on the harness's own `--num-trials` instead.
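
One way to back up that reading of the source is to call the harness's task selector with a few seeds and compare the ID sets. A rough sketch, assuming the selector can be wrapped as a function of the seed; `selection_depends_on_seed`, both toy selectors, and the task pool are hypothetical.

```python
import random

def selection_depends_on_seed(select_tasks, seeds=(0, 1, 2)):
    """Hypothetical check: True if different seeds yield different sets of task IDs."""
    # frozenset ignores ordering, so a mere shuffle of the same tasks does not count.
    return len({frozenset(select_tasks(seed)) for seed in seeds}) > 1

POOL = [f"task-{i}" for i in range(50)]  # hypothetical task pool

def sampled(seed):
    # Stand-in for a harness that draws its subset from the seed.
    return random.Random(seed).sample(POOL, 20)

def pinned(seed):
    # Stand-in for a harness given an explicit task-ID list.
    return POOL[:20]

print(selection_depends_on_seed(pinned))  # False
```

A `True` result means the seed should stay fixed. A `False` result only covers the seeds tried, so it supports the source reading rather than replacing it.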

### When the harness only exposes `--model`

Most third-party eval CLIs let you swap the model but not `thinking` or `effort`. When the user wants those dimensions, the lightest-touch approach is usually to find the one place the harness calls the LLM (grep for `litellm`, `anthropic`, `client.messages`, or `completion(`), and add a few lines that read the extra parameters from environment variables and merge them into the call kwargs. The sweep runner then sets those env vars per cell. Keep the patch confined to the agent-side call so judge or user-simulator calls are unaffected, and prefer env vars over new CLI flags since they require no argparser surgery.
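
A minimal sketch of such a patch. The variable names `SWEEP_THINKING` and `SWEEP_EFFORT` and the helper `apply_sweep_overrides` are hypothetical, and it assumes the call site forwards `thinking` and `output_config` kwargs unchanged, which depends on the client library and version.

```python
import json
import os

def apply_sweep_overrides(kwargs, env=os.environ):
    """Hypothetical helper: return a copy of kwargs with the sweep knobs merged in."""
    merged = dict(kwargs)  # copy, so kwargs shared with other callers are untouched
    thinking = env.get("SWEEP_THINKING")  # hypothetical name; holds a JSON object
    if thinking:
        merged["thinking"] = json.loads(thinking)
    effort = env.get("SWEEP_EFFORT")  # hypothetical name; "low", "medium" or "high"
    if effort:
        # Preserve any output_config keys the harness already sets.
        merged["output_config"] = {**merged.get("output_config", {}), "effort": effort}
    return merged

base = {"model": "claude-sonnet-4-6"}
cell_env = {"SWEEP_THINKING": '{"type": "adaptive"}', "SWEEP_EFFORT": "low"}
print(apply_sweep_overrides(base, cell_env))
```

Call it only at the agent's call site. With both variables unset it returns the kwargs unchanged, so the patched harness still behaves normally outside a sweep.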

After patching, run two or three tasks with the knob on versus off and check that output-token counts (or latency) actually differ before launching the full grid. If they don't, the parameter is probably being dropped somewhere in the call chain.
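
That smoke test can be sketched as a relative-change check on mean output tokens. `knob_has_effect`, the 10% threshold, and the token counts are all illustrative assumptions, not measured values.

```python
from statistics import mean

def knob_has_effect(tokens_off, tokens_on, min_change=0.10):
    """Hypothetical check: did mean output tokens move by at least min_change?"""
    base, changed = mean(tokens_off), mean(tokens_on)
    if base == 0:
        return changed > 0  # relative change is undefined at zero
    # Assumption: 10% is an arbitrary cutoff; tune it to the harness's run-to-run noise.
    return abs(changed - base) / base >= min_change

# Made-up output-token counts for the same three tasks.
print(knob_has_effect([400, 520, 480], [900, 1100, 1000]))  # True
print(knob_has_effect([400, 520, 480], [410, 515, 490]))    # False
```

With only two or three tasks this is a tripwire rather than a statistical test; on a `False`, log the outgoing request body to see whether the field survives.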

## 2. Instrumenting the run

For each (cell, example) pair, capture at minimum:

- `passed` (bool) from the judge
- `input_tokens`, `output_tokens` (sum across all turns if agentic)
- `agent_generation_seconds`: the sum of per-turn model generation time for the agent. Prefer this over raw wall-clock, which also captures retry backoff, user-simulator turns, and tool execution and is therefore sensitive to how much parallelism the run happened to be under.
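
For a multi-turn agent, the fields above can be collected roughly like this. The per-turn schema (`role`, `generation_seconds`), the helper `example_record`, and the numbers are hypothetical; it also assumes only agent turns should count toward tokens and time.

```python
def example_record(turns, passed):
    """Hypothetical helper: collapse one transcript into a (cell, example) record."""
    # Assumption: user-simulator and tool turns carry a role other than "agent".
    agent = [t for t in turns if t["role"] == "agent"]
    return {
        "passed": bool(passed),
        "input_tokens": sum(t["input_tokens"] for t in agent),
        "output_tokens": sum(t["output_tokens"] for t in agent),
        "agent_generation_seconds": sum(t["generation_seconds"] for t in agent),
    }

# Made-up transcript: two agent turns around one simulated-user turn.
turns = [
    {"role": "agent", "input_tokens": 1000, "output_tokens": 120, "generation_seconds": 2.0},
    {"role": "user", "input_tokens": 300, "output_tokens": 40, "generation_seconds": 1.0},
    {"role": "agent", "input_tokens": 1200, "output_tokens": 80, "generation_seconds": 1.5},
]
print(example_record(turns, passed=True))
```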

Then aggregate per cell:

- `pass_rate = passes / n_examples`
- `cost_per_task` = mean of `(input_tokens * price_in + output_tokens * price_out) / 1e6` using current per-model $/MTok pricing
- `cost_per_success = total_cost / passes` (infinity if zero passes)
- `seconds_per_success = total_agent_generation_seconds / passes` (infinity if zero passes)
- `p50_latency` = median `agent_generation_seconds` per task

`cost_per_success` and `seconds_per_success` are usually the two numbers that matter most, because they fold quality and efficiency into one figure. A model that is 3x cheaper per call but passes half as often is not actually cheaper.
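
Dividing numerator and denominator of `total_cost / passes` by `n_examples` gives `cost_per_task / pass_rate`, which makes the trade-off easy to check by hand. A small sketch with made-up prices and pass rates:

```python
import math

def cost_per_success(cost_per_task, pass_rate):
    # Equivalent to total_cost / passes; infinity if nothing passed.
    return cost_per_task / pass_rate if pass_rate else math.inf

# Illustrative numbers only, not measurements.
baseline = cost_per_success(0.06, 0.90)
break_even = cost_per_success(0.03, 0.45)  # half the price, half the pass rate
worse = cost_per_success(0.03, 0.30)       # half the price, a third of the pass rate

print(round(baseline, 4), round(break_even, 4), round(worse, 4))  # 0.0667 0.0667 0.1
```

In general, a model that is k times cheaper per task breaks even when its pass rate is 1/k of the baseline's.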

When the eval is a CLI rather than a library, the wrapper usually becomes a subprocess launcher. A few things tend to make that smoother:

- Check whether the CLI already has a `--save-to` or `--output-dir` flag before resorting to diffing a results directory.
- Read tokens and cost from the harness's own results file (many already record per-turn `usage` and a computed cost) rather than re-deriving from price tables.
- Make the runner resumable by skipping a cell only when its results file contains the expected number of examples, not merely when the file exists, so a crashed run can be restarted without re-paying for finished cells or accepting half-finished ones.
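
A minimal sketch of the resumability check. `cell_is_complete` is a hypothetical name, and it assumes the results file is a JSON object with an `examples` list; substitute the harness's real field.

```python
import json
from pathlib import Path

def cell_is_complete(path, n_expected):
    """Hypothetical helper: True only if the file parses and holds every example."""
    try:
        results = json.loads(Path(path).read_text())
    except (FileNotFoundError, json.JSONDecodeError):
        # Missing, or truncated by a crash mid-write: rerun the cell.
        return False
    # Assumption: finished examples are stored under an "examples" key.
    return len(results.get("examples", [])) == n_expected
```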

Launch the sweep itself from the main session as a background process. Delegating it to a subagent that then exits tends to get the process tree reaped mid-run.
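
If the launch goes through Python, one option is to start the runner in its own session with output sent to a log file. A sketch assuming a POSIX host; `launch_detached` and the script name in the usage comment are hypothetical.

```python
import subprocess
import sys

def launch_detached(args, log_path):
    """Hypothetical helper: start a Python process in a new session, logging to log_path."""
    with open(log_path, "ab") as log:
        return subprocess.Popen(
            [sys.executable, *args],
            stdin=subprocess.DEVNULL,
            stdout=log,
            stderr=subprocess.STDOUT,  # interleave errors into the same log
            start_new_session=True,    # POSIX only: calls setsid() in the child
        )

# Usage, with a hypothetical runner script:
# proc = launch_detached(["run_sweep.py"], "sweep.log")
```

A new session shields the runner from signals sent to the launcher's process group, but it may not survive a host that kills all descendants, so launching from the main session still applies.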

Parallelise aggressively: run every cell of every trial concurrently (fan out trials as separate processes, and give each a generous worker pool and per-harness concurrency setting). The API will rate-limit if needed and most harnesses already retry on 429s, so err on the side of more parallelism and let the run self-throttle. One caveat: if cells are run under different concurrency loads (for example some added later at higher parallelism), their wall-clock latency is not comparable, since retry backoff inflates duration. Tokens and cost are unaffected, but treat the time-to-last-token (TTLT) plot as indicative unless every cell ran under the same load.
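
A minimal fan-out sketch, assuming each cell can be expressed as a command plus its environment overrides. `run_all` and the job format are hypothetical.

```python
import os
import subprocess
from concurrent.futures import ThreadPoolExecutor

def run_all(jobs, max_workers=None):
    """Hypothetical helper: run (cmd, extra_env) jobs concurrently, return exit codes in order."""
    def run(job):
        cmd, extra_env = job
        # Each child gets its own environment copy, so per-cell knobs cannot leak.
        return subprocess.run(cmd, env={**os.environ, **extra_env}).returncode

    # Default to one worker per job, i.e. everything in flight at once.
    workers = max_workers or max(len(jobs), 1)
    with ThreadPoolExecutor(max_workers=workers) as pool:
        return list(pool.map(run, jobs))
```

Threads are enough here because each one only waits on a child process. Recording the worker count next to the results makes it possible to tell later which cells ran under the same load.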

It usually pays to keep the runner and the plotter as two separate scripts. The runner takes a trial identifier (an env var is fine), writes one `sweep_results_<trial>.json` per trial, and is safe to re-invoke since completed cells skip. The plotter just globs those JSONs, averages across trials, and draws; that way plot iterations cost nothing and adding or swapping a model later only reruns the missing cells.
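
The plotter's loading step might look like this sketch. `average_trials` is a hypothetical name, and it assumes each trial file is a JSON list of per-cell rows and that every trial ran the same number of examples.

```python
import json
from collections import defaultdict
from pathlib import Path
from statistics import mean

def average_trials(results_dir):
    """Hypothetical helper: map (model, thinking, effort) to trial-averaged metrics."""
    per_cell = defaultdict(list)
    for path in sorted(Path(results_dir).glob("sweep_results_*.json")):
        # Assumption: one list of per-cell dicts per file.
        for row in json.loads(path.read_text()):
            per_cell[(row["model"], row["thinking"], row["effort"])].append(row)

    averaged = {}
    for cell, rows in per_cell.items():
        rate = mean(r["pass_rate"] for r in rows)
        cost = mean(r["cost_per_task"] for r in rows)
        averaged[cell] = {
            "pass_rate": rate,
            "cost_per_task": cost,
            # Ratio of means equals pooled cost / pooled passes when trials are equal-sized.
            "cost_per_success": cost / rate if rate else float("inf"),
            "trials": len(rows),
        }
    return averaged
```

Recomputing `cost_per_success` from the means, rather than averaging it, keeps a single zero-pass trial from turning the whole cell infinite.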

Example of the minimal wrapper pattern (adapt to the user's framework; do not copy verbatim):

```python
import time

def run_cell(model, thinking, effort, examples, run_one, judge, price):
    passes, in_tok, out_tok, secs = 0, 0, 0, 0.0
    lats = []
    for ex in examples:
        t0 = time.monotonic()
        pred, usage = run_one(ex, model=model, thinking=thinking, effort=effort)
        dt = time.monotonic() - t0
        secs += dt; lats.append(dt)
        in_tok += usage.input_tokens
        out_tok += usage.output_tokens
        passes += judge(pred, ex.expected)
    cost = in_tok / 1e6 * price[0] + out_tok / 1e6 * price[1]
    n = len(examples)
    return {
        "pass_rate": passes / n,
        "cost_per_task": cost / n,
        "cost_per_success": cost / passes if passes else float("inf"),
        "secs_per_success": secs / passes if passes else float("inf"),
        "p50_latency": sorted(lats)[n // 2],
    }
```

## 3. Plotting

Produce three PNGs, all with pass rate (%) on the y-axis and a per-task average on the x-axis:

1. average **output tokens** per task (not total tokens; in multi-turn agents the repeated system prompt dominates totals and collapses every cell into a narrow band),
2. average **agent cost** per task,
3. average **time to last token** per task.

Use the same layout for all three so they read as a set. Encode every grid dimension as a visual channel rather than a text annotation, so nothing can overlap:

- **Colour = model.** One colour per family.
- **Line style = thinking.** Solid for thinking off, dashed for thinking on.
- **Marker size = effort.** Small, medium, large for low, medium, high. Connect them in effort order (not x-value order, otherwise the line zigzags whenever cost or tokens aren't monotone in effort). Avoid text labels on the points; in practice several cells land on top of each other on at least one axis and text always ends up colliding.
- **Models without an effort axis** (Haiku) appear as standalone points, one per thinking state, with their own legend entries.
- Two legends: the series legend (one entry per model x thinking, titled "dashed = thinking on" since that is the only non-obvious encoding), and a small grey marker-size legend for effort. Keep legend titles to what a reader can't infer from the entries themselves.
- Plot the mean across trials; leave error bars off unless the user asks for them.
- Drop redundant baseline cells (e.g. a model's "no thinking, no effort" point when its full effort line is already plotted).

After generating, read the PNGs back and sanity-check them as a first-time viewer would: is anything on the canvas not explained by a legend? Does any legend text state something already obvious from the entries? Fix before showing the user.

In addition to the PNGs, emit a self-contained `sweep_report.html` containing the per-cell data table and the three plots inlined as base64 `<img>` tags. Terminal image rendering is unreliable across harnesses and clients; an HTML file opens in any browser and is trivial to share. The change is small: write each figure to an `io.BytesIO` buffer, `base64.b64encode` its contents, and drop the result into `<img src="data:image/png;base64,...">`.
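
A minimal sketch of that report step, assuming matplotlib figures and a non-empty list of per-cell dicts that share the same keys. `fig_to_img` and `render_report` are hypothetical helper names.

```python
import base64
import html
import io

def fig_to_img(fig):
    """Hypothetical helper: render a matplotlib figure as an inline <img> tag."""
    buf = io.BytesIO()
    fig.savefig(buf, format="png")
    data = base64.b64encode(buf.getvalue()).decode("ascii")
    return f'<img src="data:image/png;base64,{data}">'

def render_report(rows, figs):
    """Hypothetical helper: the data table followed by the plots, as one HTML string."""
    cols = list(rows[0])  # assumption: every row has the first row's keys
    head = "".join(f"<th>{html.escape(c)}</th>" for c in cols)
    body = "".join(
        "<tr>" + "".join(f"<td>{html.escape(str(r[c]))}</td>" for c in cols) + "</tr>"
        for r in rows
    )
    imgs = "".join(fig_to_img(f) for f in figs)
    return (
        '<!DOCTYPE html><html><head><meta charset="utf-8"></head><body>'
        f"<table><tr>{head}</tr>{body}</table>{imgs}</body></html>"
    )
```

Write the returned string to `sweep_report.html` as UTF-8.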

Example plotting skeleton (adapt, do not copy verbatim):

```python
LINESTYLE = {"off": "-", "on": "--"}
EFFORT_SIZE = {"low": 7, "medium": 11, "high": 16}
for model in COLORS:
    for thinking in ("off", "on"):
        pts = sorted(cells_for(model, thinking), key=lambda r: EFFORT_ORDER[r.effort])
        xs, ys = [p.x for p in pts], [p.pass_rate for p in pts]
        ax.plot(xs, ys, LINESTYLE[thinking], color=COLORS[model],
                label=f"{model}, thinking {thinking}")
        for p, x, y in zip(pts, xs, ys):
            ax.plot([x], [y], "o", color=COLORS[model],
                    markersize=EFFORT_SIZE[p.effort],
                    markeredgecolor="white", markeredgewidth=1.2)
leg1 = ax.legend(loc="lower right", title="dashed = thinking on")
ax.add_artist(leg1)
ax.legend(handles=[plt.Line2D([], [], marker="o", color="grey", ls="",
                              markersize=EFFORT_SIZE[e], label=f"effort = {e}")
                   for e in EFFORT_SIZE], loc="center left")
```

## 4. Stating the recommendation

End with one or two sentences, not a table. Something like:

> For this eval, `claude-sonnet-4-6` with `effort=medium` and thinking off reaches the same 94% pass rate as Opus at roughly one-third the cost per success ($0.021 vs $0.068) and half the latency. Consider Opus only if the 6% it additionally solves are disproportionately high-value.

If two cells are genuinely tied, say so and name the tiebreaker (usually latency or the user's cost sensitivity). If the cheapest model already hits the ceiling, say that explicitly; it is the most actionable finding a sweep can produce. Always state the noise floor alongside the headline: at n=20 a single task is 5 percentage points, so differences smaller than that are usually not meaningful.
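
One possible way to encode that rule: treat cells less than one task away from the best pass rate as tied, then rank them by cost with time as the tiebreaker. `recommend`, the ranking order, and the numbers are illustrative assumptions.

```python
def recommend(cells, n_tasks):
    """Hypothetical helper: cheapest cell within the noise floor of the best pass rate."""
    noise = 1 / n_tasks  # one task; 0.05 at n=20
    best = max(c["pass_rate"] for c in cells)
    # The epsilon stops float rounding from counting a full one-task gap as a tie.
    tied = [c for c in cells if best - c["pass_rate"] < noise - 1e-9]
    # Assumption: cost ranks first, time breaks ties; swap for latency-sensitive users.
    return min(tied, key=lambda c: (c["cost_per_success"], c["seconds_per_success"]))

# Made-up trial-averaged cells.
cells = [
    {"name": "A", "pass_rate": 0.95, "cost_per_success": 0.070, "seconds_per_success": 40},
    {"name": "B", "pass_rate": 0.93, "cost_per_success": 0.020, "seconds_per_success": 20},
    {"name": "C", "pass_rate": 0.70, "cost_per_success": 0.010, "seconds_per_success": 10},
]
print(recommend(cells, n_tasks=20)["name"])  # B
```

One task is the resolution of a single trial, not a confidence interval, so trial-to-trial spread can exceed it and is worth a look before calling a winner.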
