<!-- Copyright 2026 Anthropic PBC -->
<!-- SPDX-License-Identifier: Apache-2.0 -->

# tau2-bench specifics for the sweep

> **Prerequisites.** This file assumes tau2-bench is already installed and the 1-task smoke test passes. If not, follow the workshop's `TAU_BENCH_SETUP.md`, or in short: `git clone https://github.com/sierra-research/tau2-bench`, `cd tau2-bench`, `pip install -e .` in a fresh Python 3.12+ venv, then put `ANTHROPIC_API_KEY` in `.env`. On Python 3.13 you also need `pip install audioop-lts`, or every `tau2 run` crashes in `voice.utils.audio_preprocessing`. The plotter needs `pip install matplotlib` (not in tau2's deps).

Read this alongside `sweep.md` when the eval under test is Sierra's `tau2-bench`. Everything here is a concrete instantiation of the generic guidance for that harness and the workshop demo; none of it changes the general method.

## Task set (workshop demo)

To save time, run a difficulty-stratified 20-task subset (ranked by Haiku baseline pass rate across 3 trials) instead of all 50 airline tasks. Pass it via `--task-ids`:

```
0 1 2 6 8 9 10 11 14 15 16 17 18 19 20 22 31 33 41 42
```

The set is 5 hard-but-solvable tasks (Haiku 0/3, Opus-high 2-3/3), all 5 Haiku-1/3 tasks, all 8 Haiku-2/3 tasks, and 2 easy anchors; task 7 is excluded because no configuration solves it. If the user wants to regenerate this list, the procedure is: run Haiku-off on all 50 tasks a few times, bucket by pass count, and sample across buckets.
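
A minimal sketch of that bucket-and-sample step, assuming you have already collected per-task pass/fail lists from 3 baseline trials. The function name, its parameters, and reading "easy anchors" as the 3/3 bucket are assumptions for illustration, not part of tau2.

```python
import random
from collections import defaultdict

# Bucket sizes from the demo set; mapping "easy anchors" to 3/3 is an assumption.
QUOTA = {0: 5, 1: 5, 2: 8, 3: 2}


def stratified_subset(passes: dict[str, list[bool]], quota: dict[int, int],
                      exclude: frozenset[str] = frozenset(), seed: int = 0) -> list[str]:
    """Hypothetical helper: sample up to quota[k] tasks that passed k baseline trials."""
    buckets = defaultdict(list)
    for task_id, trials in passes.items():
        if task_id not in exclude:
            buckets[sum(trials)].append(task_id)

    rng = random.Random(seed)  # fixed seed so the subset is reproducible
    chosen = []
    for pass_count, n in sorted(quota.items()):
        pool = sorted(buckets[pass_count], key=int)
        chosen += rng.sample(pool, min(n, len(pool)))  # small buckets are taken whole
    return sorted(chosen, key=int)
```

Baseline counts alone cannot tell "hard" from "unsolvable", so put every 0/3 task that the strongest configuration also fails (task 7 in the demo) into `exclude`.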

## Injecting thinking/effort

tau2's CLI only exposes `--agent-llm`, so thinking and effort have to be injected in code. The agent-side completion call lives in `src/tau2/agent/llm_agent.py` inside `_generate_next_message`. Add a helper to that file that reads two env vars and returns the extra completion kwargs they imply:

```python
def _sweep_extra_kwargs() -> dict:
    import json, os
    extra = {}
    thinking = os.environ.get("TAU2_AGENT_THINKING", "").strip()
    effort = os.environ.get("TAU2_AGENT_EFFORT", "").strip()
    if thinking:
        extra["thinking"] = json.loads(thinking)
    if effort:
        extra["output_config"] = {"effort": effort}
    if thinking or effort:
        extra["temperature"] = 1
        extra["max_tokens"] = 16000
    return extra
```

Then change every `generate(...)` call in the file to pass `**{**self.llm_args, **_sweep_extra_kwargs()}`. The file defines three agent classes (`LLMAgent`, `LLMGTAgent`, `LLMSoloAgent`) and each spreads `**self.llm_args,` into its own `generate(` call; patch all three (a `replace_all` on `**self.llm_args,\n        )` is the path of least resistance). This keeps the user-simulator and judge paths untouched, since those live in different modules.
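
If you script that replacement, a count check catches a partial patch. This is a sketch assuming the upstream file still closes each call with the 8-space indentation quoted in the search string; `patch_agent_source` is a hypothetical name.

```python
# Assumes the upstream formatting matches this string exactly.
OLD = "**self.llm_args,\n        )"
NEW = "**{**self.llm_args, **_sweep_extra_kwargs()},\n        )"


def patch_agent_source(source: str, expected: int = 3) -> str:
    """Hypothetical helper: rewrite one generate() call per agent class, or fail loudly."""
    found = source.count(OLD)
    if found != expected:
        # Also fires on an already patched file, where OLD no longer occurs.
        raise ValueError(f"expected {expected} call sites, found {found}")
    return source.replace(OLD, NEW)
```

Apply it to the text of `src/tau2/agent/llm_agent.py` and write the result back. The two dicts are merged into one on purpose: `generate(**a, **b)` raises `TypeError` when both contain the same key (for example, if `llm_args` already sets `temperature`), whereas `{**a, **b}` lets the sweep value win.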

Do not use LiteLLM's `reasoning_effort` here; it maps to `thinking: {"type": "enabled"}`, which `claude-opus-4-7` rejects.

`llm_agent.py` also has ~15 pre-existing Pyright diagnostics (list invariance between `APICompatibleMessage` and `Message`, attribute access on the Optional `actions`) that surface as soon as you edit it. They are unrelated to the patch; ignore them.

## Runner wiring

This 14-cell list already encodes the per-model thinking and effort constraints (Haiku rejects `adaptive` and has no `effort` parameter; Sonnet and Opus take both):

```python
CELLS = []
# Haiku: 2 cells (no effort axis; "on" uses budget_tokens, not adaptive)
for thinking_label, thinking_json in [("toff", ""), ("ton", '{"type":"enabled","budget_tokens":4096}')]:
    CELLS.append({"model": "claude-haiku-4-5", "thinking_label": thinking_label,
                  "thinking_json": thinking_json, "effort": ""})
# Sonnet and Opus: 6 cells each
for model in ["claude-sonnet-4-6", "claude-opus-4-7"]:
    for thinking_label, thinking_json in [("toff", ""), ("ton", '{"type":"adaptive"}')]:
        for effort in ["low", "medium", "high"]:
            CELLS.append({"model": model, "thinking_label": thinking_label,
                          "thinking_json": thinking_json, "effort": effort})
```

Drop a model from this list only if the user lacks API access to it; do not trim for cost or time.

- Models are addressed through LiteLLM as `anthropic/claude-<id>`. The `model` values in `CELLS` already start with `claude-`, so only prepend `anthropic/`.
- Fix the user simulator across all cells: `--user-llm anthropic/claude-haiku-4-5`.
- `--save-to <name>` takes a **slug, not a path**: tau2 always writes under `data/simulations/<name>/results.json`, so pass `--save-to sonnet_ton_ehigh_tr0`, not `--save-to data/simulations/sonnet_ton_ehigh_tr0` (the latter double-nests). Use a slug that encodes model, thinking, effort, and trial so reruns skip complete cells.
- Pass `--max-concurrency 10` to each tau2 run, and launch every cell of every trial as a parallel subprocess from the sweep script.
- `--seed` is forwarded to the LLM call but Anthropic ignores it, so don't pass it; a "trial" is just an independent rerun.
- `--num-tasks N` takes `tasks[:N]`; prefer `--task-ids ...` so the set is explicit.
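
These rules can be sketched as one command and one environment per cell and trial. The `enone` slug for cells without an effort axis and the helper names are this sketch's own.

```python
import os
import subprocess

TASK_IDS = "0 1 2 6 8 9 10 11 14 15 16 17 18 19 20 22 31 33 41 42".split()


def cell_slug(cell: dict, trial: int) -> str:
    """Hypothetical helper: encode model, thinking, effort, and trial in the slug."""
    family = cell["model"].split("-")[1]  # "claude-sonnet-4-6" gives "sonnet"
    effort = cell["effort"] or "none"  # assumed label for the Haiku cells
    return f"{family}_{cell['thinking_label']}_e{effort}_tr{trial}"


def build_job(cell: dict, trial: int) -> tuple[list[str], dict[str, str]]:
    """Hypothetical helper: return the argv and environment for one tau2 run."""
    cmd = [
        "tau2", "run",
        "--domain", "airline",
        "--agent-llm", f"anthropic/{cell['model']}",
        "--user-llm", "anthropic/claude-haiku-4-5",
        "--max-concurrency", "10",
        "--save-to", cell_slug(cell, trial),
        "--task-ids", *TASK_IDS,
    ]
    # Always set both vars so an "off" cell cannot inherit a value from the parent shell.
    env = {**os.environ,
           "TAU2_AGENT_THINKING": cell["thinking_json"],
           "TAU2_AGENT_EFFORT": cell["effort"]}
    return cmd, env


def launch_all(cells: list[dict], trials: int = 3) -> list[int]:
    """Start every run first, then wait, so they all execute in parallel."""
    jobs = [build_job(cell, trial) for trial in range(trials) for cell in cells]
    procs = [subprocess.Popen(cmd, env=env) for cmd, env in jobs]
    return [proc.wait() for proc in procs]
```

`launch_all(CELLS)` would start 14 × 3 = 42 processes and return their exit codes. Passing `env` per process, rather than mutating `os.environ`, keeps each cell's knobs out of the others.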

## Reading results

Each `results.json` has a `simulations` list. Per simulation:

- `reward_info.reward` (1.0 = pass)
- `agent_cost` (pre-computed $; no need to re-price)
- `messages[*].usage.completion_tokens` with `role == "assistant"` for output-token totals
- `messages[*].generation_time_seconds` with `role == "assistant"` summed gives agent generation time per task (the latency metric; do not use the top-level `duration`, which includes retry backoff and user-sim turns)
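
A minimal sketch that reduces those fields to one row per cell. The output key names are hypothetical, and treating missing or null fields as zero is an assumption that can hide crashed simulations, so check `n` as well.

```python
from statistics import mean


def summarize_cell(results: dict) -> dict:
    """Hypothetical helper: per-task means from a parsed results.json."""
    passed, cost, tokens, latency = [], [], [], []
    for sim in results["simulations"]:
        # The role filter drops user-simulator and tool messages.
        agent_msgs = [m for m in sim["messages"] if m.get("role") == "assistant"]
        # Assumption: missing or null fields count as zero (and as a fail).
        passed.append((sim.get("reward_info") or {}).get("reward") == 1.0)
        cost.append(sim.get("agent_cost") or 0.0)
        tokens.append(sum((m.get("usage") or {}).get("completion_tokens") or 0
                          for m in agent_msgs))
        latency.append(sum(m.get("generation_time_seconds") or 0.0 for m in agent_msgs))
    return {
        "n": len(passed),
        "pass_rate": sum(passed) / len(passed),
        "cost_per_task": mean(cost),
        "output_tokens_per_task": mean(tokens),
        "latency_s_per_task": mean(latency),
    }
```

Call it with the parsed contents of `data/simulations/<name>/results.json`.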

For the pre-sweep sanity check (running 2-3 tasks with knobs on vs off to confirm the patch is actually plumbed through), the quickest signal is the cost in the terminal's `Agent Performance Metrics` panel: haiku-4-5 no-knobs on task 0 runs ~$0.018, opus-4-7 thinking-adaptive+effort-high on the same task runs ~$0.12. Anything in between with thinking/effort set means the env vars didn't reach the call. If you want to read it from the file instead:

```bash
python3 -c "import json,glob; p=sorted(glob.glob('data/simulations/*/results.json'))[-1]; d=json.load(open(p)); s=d['simulations'][0]; out=sum((m.get('usage') or {}).get('completion_tokens',0) for m in s['messages'] if m.get('role')=='assistant'); print('file:',p); print('output_tokens:',out); print('cost:',s['agent_cost'])"
```
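
To automate the on-vs-off comparison, one option is to compare output tokens for the same model and tasks. This sketch assumes `completion_tokens` includes thinking tokens and that the "on" run uses thinking plus high effort; the helper names and the 1.2 threshold are hypothetical, not measured values.

```python
def output_tokens(results: dict) -> int:
    """Total agent completion tokens across all simulations in a parsed results.json."""
    return sum((m.get("usage") or {}).get("completion_tokens") or 0
               for sim in results["simulations"]
               for m in sim["messages"] if m.get("role") == "assistant")


def knobs_look_plumbed(off: dict, on: dict, min_ratio: float = 1.2) -> bool:
    """Hypothetical check: True if the "on" run emitted clearly more tokens than "off"."""
    if len(off["simulations"]) != len(on["simulations"]):
        raise ValueError("run the same tasks in both configurations")
    # min_ratio is an assumed margin over run-to-run noise; tune it for your model.
    return output_tokens(on) > min_ratio * output_tokens(off)
```

With only 2-3 tasks this is a heuristic, so treat `False` as a reason to inspect the patch rather than proof it is broken.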

## Outputs

Write one `sweep_results_<trial>.json` per trial. Then write a separate `plot.py` that globs those files, averages each cell across trials, and emits `sweep_tokens.png`, `sweep_cost.png`, `sweep_latency.png`, and a self-contained `sweep_report.html` (data table + the three plots inlined as base64), using the encoding in `sweep.md` section 3. The HTML file is the deliverable to point the user at; the PNGs are for embedding elsewhere.
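
A sketch of the non-plotting half of `plot.py` (averaging and inlining). It assumes each trial file is a JSON list of rows with a `cell` key plus the metrics named in `METRICS`; that schema and the helper names are hypothetical.

```python
import base64
import glob
import html
import json
from collections import defaultdict
from pathlib import Path
from statistics import mean

# Assumed row schema: {"cell": str, "pass_rate": float, "tokens": float, ...}
METRICS = ["pass_rate", "tokens", "cost", "latency"]


def load_trials(pattern: str = "sweep_results_*.json") -> list[list[dict]]:
    """One list of rows per trial file."""
    return [json.loads(Path(p).read_text()) for p in sorted(glob.glob(pattern))]


def average_trials(trials: list[list[dict]]) -> dict[str, dict[str, float]]:
    """Mean of each metric per cell, over the trials that contain that cell."""
    by_cell = defaultdict(list)
    for rows in trials:
        for row in rows:
            by_cell[row["cell"]].append(row)
    return {cell: {k: mean(r[k] for r in rows) for k in METRICS}
            for cell, rows in sorted(by_cell.items())}


def build_report(averages: dict[str, dict[str, float]], pngs: dict[str, bytes]) -> str:
    """HTML page with the data table and each PNG embedded as a data URI."""
    head = "".join(f"<th>{k}</th>" for k in ["cell", *METRICS])
    body = ""
    for cell, vals in averages.items():
        values = "".join(f"<td>{vals[k]:.3f}</td>" for k in METRICS)
        body += f"<tr><td>{html.escape(cell)}</td>{values}</tr>"
    images = ""
    for name, data in pngs.items():
        encoded = base64.b64encode(data).decode("ascii")
        images += f'<img alt="{html.escape(name)}" src="data:image/png;base64,{encoded}">'
    return f"<!doctype html><table><tr>{head}</tr>{body}</table>{images}"
```

Once matplotlib has saved the three PNGs, pass their bytes as `pngs` and write the returned string to `sweep_report.html`.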

## Launching the sweep as a background process

Do **not** launch the runner with `nohup python sweep_runner.py > out &` from a shell-out tool: the `&` makes the shell fork and return exit 0 immediately, which shows up as a "background task completed" notification the instant the sweep starts and can look identical to a real completion. Prefer the harness's native background-launch (`run_in_background: true` on the Bash tool) so the notification fires when the sweep actually exits. If you must use `nohup ... &`, always follow up with `pgrep -f sweep_runner` before trusting any completion signal.
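
The false completion signal is easy to reproduce without tau2. This sketch assumes a POSIX `sh`; the one-second failing job is a hypothetical stand-in for the runner.

```python
import subprocess

JOB = "sleep 1; exit 3"  # hypothetical stand-in for a sweep that fails


def launch(job: str, background: bool) -> int:
    """Return the exit code the launching shell reports."""
    script = f"({job}) >/dev/null 2>&1" + (" &" if background else "")
    return subprocess.run(["sh", "-c", script]).returncode


background_code = launch(JOB, background=True)   # shell exits without waiting for the job
foreground_code = launch(JOB, background=False)  # shell waits and passes the status through
print(background_code, foreground_code)  # 0 3
```

The backgrounded launch reports success before the job has finished, and the job's real failure status never reaches the caller.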

Note that the Bash tool has a hard 10-minute timeout even on background tasks. A subset of the grid (e.g. one model at low concurrency) may finish under that, but the full 14-cell × 3-trial grid usually will not. This is why the runner must be resumable: if the timeout fires, just relaunch it. A cell is "done" only when its results file contains the expected number of simulations, so a relaunch skips finished cells, reruns partials, and picks up where it left off without re-paying for completed work.
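
A minimal sketch of that "done" test, assuming one simulation per task per run (so 20 for the demo subset). The helper names are hypothetical.

```python
import json
from pathlib import Path

SIM_ROOT = Path("data/simulations")


def is_done(slug: str, expected: int, root: Path = SIM_ROOT) -> bool:
    """Hypothetical helper: True only if results.json holds all expected simulations."""
    try:
        results = json.loads((root / slug / "results.json").read_text())
        return len(results["simulations"]) == expected
    except (FileNotFoundError, json.JSONDecodeError, KeyError):
        # Never started, or killed mid-write: treat as not done.
        return False


def pending(slugs: list[str], expected: int = 20, root: Path = SIM_ROOT) -> list[str]:
    """Slugs a relaunch still has to run (assumes one simulation per task)."""
    return [slug for slug in slugs if not is_done(slug, expected, root)]
```

Checking the count rather than file existence is what keeps a timed-out partial from being skipped. Before relaunching a partial, check how your tau2 version treats an existing `--save-to` directory.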
